# Hosting the research agent

This directory deploys the research agent from
[`00_The_one_liner_research_agent.ipynb`](../00_The_one_liner_research_agent.ipynb)
through three tiers: local Docker, Modal, and Kubernetes. The agent, the
container image, and the HTTP interface are the **same** across all three;
only the operational machinery around the container changes.

Walk through [`07_Hosting_the_agent.ipynb`](../07_Hosting_the_agent.ipynb) for
the full narrative.

## Interface contract

All three tiers conform to this contract, and the Kubernetes gateway relies on
it to route requests.

```
The agent image exposes:

  GET  /health
       → 200 {"status": "ok"}
       Liveness check for orchestration.

  POST /sessions/{session_id}/messages
       Body: {"prompt": "<user message>"}
       → 200 text/event-stream
         event: message  - data is a serialized SDK message
                           (SystemMessage | AssistantMessage | ResultMessage)
         event: done     - turn complete
         event: error    - data is {"message": "..."}
       Resumes the session if it exists; creates it otherwise.
       Stream contains ONLY the new turn's events, not history.

  session_id MUST match ^[A-Za-z0-9][A-Za-z0-9_-]{0,63}$. Invalid → 400.

  Port: 8000
  Required env: ANTHROPIC_API_KEY
  Optional env: MODEL (default: claude-sonnet-5-5),
                CLAUDE_CONFIG_DIR (default: /data; mount this for persistence),
                AGENT_AUTH_TOKEN (when set, /sessions/* requires
                                  Authorization: Bearer <token>; /health stays open)

  ⚠️  SECURITY: This server has no authentication by default. It MUST sit
      behind a gateway/proxy that (1) authenticates callers and (2) only
      forwards session_ids that belong to the authenticated caller. Do not
      expose port 8000 to the internet directly.

      If there is no gateway (tier 2: Modal hands out a public tunnel), set
      AGENT_AUTH_TOKEN. It is a minimal stand-in for a gateway, not a
      replacement: it does not scope session_ids to callers.

  LIFECYCLE: The server does not self-terminate. The orchestrator is
      responsible for killing idle containers.
```
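
A minimal client sketch for this contract: it checks the `session_id` pattern,
posts one turn, and reads the event stream. The helper names
(`valid_session_id`, `send_message`, `read_turn`) and the `AGENT_URL` variable
are hypothetical, not part of this repo. It assumes port 8000 is published on
the local machine, that each event carries a single `data:` line, and that the
server closes the stream once the turn ends.

```bash
# Assumption: port 8000 is published locally. AGENT_URL is a hypothetical name.
AGENT_URL="${AGENT_URL:-http://127.0.0.1:8000}"

# Hypothetical helper: same pattern the server enforces with a 400.
valid_session_id() {
  local re='^[A-Za-z0-9][A-Za-z0-9_-]{0,63}$'
  [[ "$1" =~ $re ]]
}

# Hypothetical helper: POST one turn. $1 = session_id, $2 = JSON body.
send_message() {
  local session_id="$1" body="$2"
  if ! valid_session_id "$session_id"; then
    echo "invalid session_id: $session_id" >&2
    return 2
  fi
  # -N disables output buffering so events show up as they arrive.
  local args=(-sS -N --fail -H 'Content-Type: application/json' -d "$body")
  # Send the bearer token only when one is configured.
  if [[ -n "${AGENT_AUTH_TOKEN:-}" ]]; then
    args+=(-H "Authorization: Bearer $AGENT_AUTH_TOKEN")
  fi
  curl "${args[@]}" "$AGENT_URL/sessions/$session_id/messages"
}

# Hypothetical helper: print message data to stdout and error data to stderr.
# Succeeds only if a done event arrived and no error event did.
# Assumption: one data line per event, and the server closes the stream.
read_turn() {
  local line event="message" saw_done=0 saw_error=0
  while IFS= read -r line; do
    line="${line%$'\r'}"  # tolerate CRLF line endings
    case "$line" in
      "event: "*)
        event="${line#event: }"
        if [[ "$event" == "done" ]]; then saw_done=1; fi
        if [[ "$event" == "error" ]]; then saw_error=1; fi
        ;;
      "data: "*)
        if [[ "$event" == "message" ]]; then printf '%s\n' "${line#data: }"; fi
        if [[ "$event" == "error" ]]; then printf '%s\n' "${line#data: }" >&2; fi
        ;;
      "") event="message" ;;  # a blank line ends the event; reset to the SSE default
    esac
  done
  (( saw_done && ! saw_error ))
}
```

With the functions sourced, run
`send_message demo-1 '{"prompt": "Hello"}' | read_turn`. A second call with the
same `demo-1` id resumes that session and streams only the new turn.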
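
Because the server never exits on its own, something outside the container has
to track idleness. One possible approach for local Docker, sketched here under
assumptions rather than taken from this repo's tiers: keep a marker file per
container, refresh it on activity, and stop containers whose marker has gone
stale. `STATE_DIR`, `IDLE_MINUTES`, `mark_active`, `reap_idle`, and the
15-minute threshold are all hypothetical.

```bash
# Hypothetical settings: where markers live and how long counts as idle.
STATE_DIR="${STATE_DIR:-/tmp/agent-activity}"
IDLE_MINUTES="${IDLE_MINUTES:-15}"

# Hypothetical helper: record activity for the container named $1.
mark_active() {
  mkdir -p "$STATE_DIR" && touch "$STATE_DIR/$1"
}

# Hypothetical helper: stop each container whose marker is older than the limit.
reap_idle() {
  local marker name
  [[ -d "$STATE_DIR" ]] || return 0
  while IFS= read -r marker; do
    name="$(basename "$marker")"
    # Keep the marker if the stop fails, so the next pass retries it.
    if docker stop "$name" >/dev/null; then
      rm -f "$marker"
    fi
  done < <(find "$STATE_DIR" -type f -mmin "+$IDLE_MINUTES")
}
```

The caller would run `mark_active` when a turn starts and ends, and `reap_idle`
on a timer. A single turn that outlasts `IDLE_MINUTES` would still be stopped,
so the threshold should exceed the longest expected turn.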

## Directory layout

```
hosting/
  README.md            ← you are here
  Dockerfile           ← shared agent image (build context = claude_agent_sdk/)
  Dockerfile.dockerignore
  server.py            ← FastAPI + SSE server (the hybrid path)
  run_once.py          ← ephemeral path: one prompt, print result, exit
  entrypoint.sh        ← dispatches: ephemeral run vs. start server
  requirements.txt
  .env.example         ← ANTHROPIC_API_KEY, MODEL
  docker/              ← Tier 1: local Docker / docker-compose
  modal/               ← Tier 2: Modal Sandbox
  kubernetes/          ← Tier 3: pod-per-session on your own k8s cluster
```

## Build

The Docker build context is the **parent** directory (`claude_agent_sdk/`), not
`hosting/`, because the image needs `research_agent/` and `utils/` alongside
`hosting/`:

```bash
cd claude_agent_sdk/
docker build -f hosting/Dockerfile -t research-agent .
```

> The build uses the sibling `Dockerfile.dockerignore` (note the prefixed name),
> which requires BuildKit, the default builder in Docker 23.0+ and Docker
> Desktop. On an older engine, run the build with `DOCKER_BUILDKIT=1`.
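
A rough local smoke test, combining the BuildKit flag with the port, env vars,
and `/data` mount from the interface contract. It passes the `serve` argument
so that `entrypoint.sh` starts the server. The function names, the container
name, and the `research-agent-data` volume are hypothetical.

```bash
# Hypothetical helper: run from claude_agent_sdk/. The variable forces BuildKit
# on older engines.
build_agent() {
  DOCKER_BUILDKIT=1 docker build -f hosting/Dockerfile -t research-agent .
}

# Hypothetical helper: start the container in the background.
# The "serve" argument makes entrypoint.sh start the server.
run_agent() {
  : "${ANTHROPIC_API_KEY:?set ANTHROPIC_API_KEY first}"
  # Publish on loopback only, since the server has no authentication by default.
  # "-e NAME" with no value copies the variable from the exported environment.
  docker run -d --name research-agent \
    -p 127.0.0.1:8000:8000 \
    -e ANTHROPIC_API_KEY \
    -v research-agent-data:/data \
    research-agent serve
}

# Hypothetical helper: poll /health up to 30 times, one second apart.
wait_healthy() {
  local attempt
  for attempt in {1..30}; do
    if curl -fs http://127.0.0.1:8000/health >/dev/null; then
      return 0
    fi
    sleep 1
  done
  return 1
}
```

With `ANTHROPIC_API_KEY` exported, run
`build_agent && run_agent && wait_healthy`. The named volume outlives the
container, so the contents of `/data` survive when the container is recreated.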
