# Tier 1: Local Docker

Runs the shared image locally, in one of two modes:

## Ephemeral (no server)

One prompt, one process, then exit. Good for self-contained jobs (batch
processing, one-off analysis) where there's no conversation to resume.

```bash
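cd claude_agent_sdk/
# The build context is this directory; the Dockerfile lives in hosting/.
docker build -f hosting/Dockerfile -t research-agent .
# --rm deletes the container as soon as the process exits.
docker run --rm \
  -e ANTHROPIC_API_KEY="$ANTHROPIC_API_KEY" \
  -e PROMPT="What is the Claude Agent SDK?" \
  research-agent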
```
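
For batch work, the same command can be looped over a file with one prompt per
line. A minimal sketch: `run_batch` and its two arguments are hypothetical, and
it saves each container's stdout to a file and counts the runs that exit
non-zero.

```bash
# Hypothetical helper: one throwaway container per non-empty line.
run_batch() {
  prompts_file="$1"
  out_dir="$2"
  mkdir -p "$out_dir"
  n=0
  failed=0
  # The "|| [ -n ... ]" clause keeps a last line that has no trailing newline.
  while IFS= read -r prompt || [ -n "$prompt" ]; do
    if [ -z "$prompt" ]; then continue; fi
    n=$((n + 1))
    # Redirect stdin so nothing in the loop body consumes the prompts file.
    docker run --rm \
      -e ANTHROPIC_API_KEY="$ANTHROPIC_API_KEY" \
      -e PROMPT="$prompt" \
      research-agent > "$out_dir/$n.txt" < /dev/null || failed=$((failed + 1))
  done < "$prompts_file"
  echo "ran=$n failed=$failed"
}
```

Call it as `run_batch prompts.txt out/`. Each prompt gets a fresh container, so
no context carries over from one line to the next.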

## Hybrid (with a server)

Starts the FastAPI server and mounts `./sessions` at `/data` so conversations
survive container restarts.

```bash
cd claude_agent_sdk/hosting/docker/
docker compose up --build
```
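
`docker compose up` holds the terminal, and the server may not accept requests
right away. For scripted use, one option is to poll `/health` before sending
anything. A minimal sketch: `wait_for_health` and its defaults (30 tries, one
second apart) are hypothetical, and it assumes `/health` returns a 2xx status
once the server is ready.

```bash
# Hypothetical helper: poll a URL until it answers or the tries run out.
# Assumption: /health returns 2xx once the server is ready.
wait_for_health() {
  url="${1:-http://localhost:8000/health}"
  tries="${2:-30}"
  i=0
  while [ "$i" -lt "$tries" ]; do
    # -f makes curl exit non-zero on HTTP errors (400 and above).
    if curl -fs -o /dev/null "$url"; then
      return 0
    fi
    i=$((i + 1))
    sleep 1
  done
  echo "server not ready after $tries tries" >&2
  return 1
}
```

For example, `docker compose up --build -d && wait_for_health` starts the
server in the background and returns once it responds.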

Then, from another shell:

```bash
# First turn. -N turns off curl's output buffering.
curl -N -X POST http://localhost:8000/sessions/demo-1/messages \
  -H 'Content-Type: application/json' \
  -d '{"prompt":"What are the latest AI agent trends?"}'

# Follow-up on the same session (demo-1): the agent remembers the first turn.
curl -N -X POST http://localhost:8000/sessions/demo-1/messages \
  -H 'Content-Type: application/json' \
  -d '{"prompt":"Tell me more about the second one."}'

# Health check.
curl http://localhost:8000/health
```
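
Hand-written JSON bodies break when a prompt contains quotes or backslashes. A
minimal sketch of a wrapper around the same endpoint: `send_message` is a
hypothetical name, and it assumes single-line prompts with no control
characters (it escapes only `\` and `"`).

```bash
# Hypothetical helper: send_message <session> <prompt>
# Assumption: the prompt is one line with no control characters.
send_message() {
  session="$1"
  # Escape backslashes first, then double quotes, so the JSON string stays valid.
  escaped=$(printf '%s' "$2" | sed -e 's/\\/\\\\/g' -e 's/"/\\"/g')
  curl -N -X POST "http://localhost:8000/sessions/$session/messages" \
    -H 'Content-Type: application/json' \
    -d "{\"prompt\":\"$escaped\"}"
}
```

For example, `send_message demo-1 'What does "agentic" mean here?'` continues
the `demo-1` conversation. For multi-line prompts, a real JSON encoder such as
`jq` is the safer choice.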

Stop the container, run `docker compose up` again, and send another follow-up.
The agent still has context because `/data` is backed by `./sessions` on the
host.
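
That restart check can be scripted. A minimal sketch, run from
`claude_agent_sdk/hosting/docker/` after at least one message has been sent:
`check_persistence`, the 30-try limit, and the follow-up prompt are
hypothetical, and it assumes the server writes files under `/data` and that
`/health` returns a 2xx status when ready.

```bash
# Hypothetical helper: recreate the container, then ask about an earlier turn.
# Assumptions: session state is stored under /data; /health is 2xx when ready.
check_persistence() {
  session="${1:-demo-1}"
  base="http://localhost:8000"

  # Removes the container; the host directory ./sessions is left in place.
  docker compose down || return 1
  if [ -z "$(ls -A ./sessions 2>/dev/null)" ]; then
    echo "./sessions is empty, nothing to resume" >&2
    return 1
  fi

  docker compose up -d || return 1
  # Retry the health check once per second, giving up after 30 failures.
  i=0
  until curl -fs -o /dev/null "$base/health"; do
    i=$((i + 1))
    if [ "$i" -ge 30 ]; then return 1; fi
    sleep 1
  done

  curl -N -X POST "$base/sessions/$session/messages" \
    -H 'Content-Type: application/json' \
    -d '{"prompt":"What was my first question?"}'
}
```

Using `down` rather than `stop` makes the check stricter: the container's own
filesystem is discarded, so any context the agent recalls should have come from
the mount.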
