# Tier 3 — Kubernetes (pod-per-session)

> Part of the [Agent SDK hosting cookbook](../../07_Hosting_the_agent.ipynb).
> If you haven't picked a hosting tier yet, start there — it covers when a
> managed option is the better fit and when you actually need this.

Run the agent on a Kubernetes cluster where every session gets its own
isolated pod, with network-level controls ensuring agent pods can only reach
the Anthropic API.

```
                     ┌──────────────────────────────────────────────────┐
                     │                  Kubernetes                      │
                     │                                                  │
  curl / SDK ──────► Gateway (FastAPI)                                  │
                     │  ├─ creates/deletes agent pods via K8s API       │
                     │  ├─ routes /sessions/{id}/messages to right pod  │
                     │  └─ session → pod mapping stored in Redis        │
                     │                                                  │
              ┌──────┴──────┐                                           │
              │             │                                           │
          Agent Pod    Agent Pod ──► Egress Proxy ──► api.anthropic.com │
          (session A)  (session B)      ▲                               │
              │             │            │                               │
              │     NetworkPolicy: pods can ONLY reach egress-proxy     │
              │                                                         │
            Redis (session → pod-IP mapping)                            │
                     │                                                  │
                     └──────────────────────────────────────────────────┘
```

The agent image is the **same one** Tier 1 builds from
[`hosting/Dockerfile`](../Dockerfile). Same image, different machinery: instead
of a single container or a Modal sandbox, the gateway gives each session its
own pod and the cluster enforces what that pod can reach.

> **Before you self-host:** if you just want a hosted agent without running
> infrastructure, use Anthropic's managed option — see the
> [Hosting overview](../README.md). This guide is for teams that need the
> agent on their own Kubernetes cluster (regulated environments, existing
> platform, custom networking).


## Why each piece exists

**Gateway** — Each user session gets its own agent pod. Something has to create
those pods on demand, route traffic to the right one, and clean them up when
sessions go idle. That's the gateway. It talks to the Kubernetes API to manage
pod lifecycles and uses Redis to remember which session maps to which pod IP.
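
A minimal sketch of idle cleanup, using a last-activity timestamp per
session. `reap_idle`, `IDLE_TIMEOUT_S`, and the `delete_pod` callback are
hypothetical names, and the timestamps sit in a plain dict; the real logic
lives in [`gateway/main.py`](./gateway/main.py).

```python
import time
from typing import Callable, Optional

IDLE_TIMEOUT_S = 15 * 60  # sample value for this sketch


def reap_idle(
    last_seen: dict[str, float],
    delete_pod: Callable[[str], None],  # hypothetical K8s API wrapper
    now: Optional[float] = None,
) -> list[str]:
    """Delete pods for sessions idle longer than the timeout; return their IDs."""
    now = time.time() if now is None else now
    idle = [sid for sid, ts in last_seen.items() if now - ts > IDLE_TIMEOUT_S]
    for sid in idle:
        delete_pod(sid)
        # Forget the session only after the delete succeeds, so a failed
        # delete is retried on the next sweep.
        del last_seen[sid]
    return idle


deleted: list[str] = []
seen = {"demo": 0.0, "fresh": 950.0}
reap_idle(seen, deleted.append, now=1000.0)
print(deleted)  # ['demo']
```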

**Egress proxy + NetworkPolicy** — Agents run arbitrary code. This pair ensures
agent pods can reach `api.anthropic.com` and *nothing else*. The NetworkPolicy
blocks all outbound traffic except to the egress proxy (port 443) and DNS
(port 53). The egress proxy terminates TLS from the agent, then re-encrypts the
request to Anthropic's API. Apart from those two exceptions, any attempt to
reach the internet, other services, or other namespaces is dropped at the
network level.
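
The rough shape of such a policy, sketched as a manifest built in Python. The
`role=agent` label and `claude-agent` namespace appear elsewhere in this guide;
the policy name and the proxy pod label are placeholders. The
authoritative version is
[`manifests/network-policy.yaml`](./manifests/network-policy.yaml).

```python
import json


def egress_policy(namespace: str = "claude-agent") -> dict:
    """Allow agent pods to reach only the egress proxy and DNS."""
    return {
        "apiVersion": "networking.k8s.io/v1",
        "kind": "NetworkPolicy",
        # Policy name is hypothetical.
        "metadata": {"name": "agent-egress-lockdown", "namespace": namespace},
        "spec": {
            "podSelector": {"matchLabels": {"role": "agent"}},
            # Selecting pods for Egress denies whatever no rule allows.
            "policyTypes": ["Egress"],
            "egress": [
                {
                    # Placeholder: use the label on your proxy pods (same namespace).
                    "to": [{"podSelector": {"matchLabels": {"PROXY_LABEL_KEY": "PROXY_LABEL_VALUE"}}}],
                    "ports": [{"protocol": "TCP", "port": 443}],
                },
                {
                    # No "to" field: DNS to any destination is allowed.
                    "ports": [
                        {"protocol": "UDP", "port": 53},
                        {"protocol": "TCP", "port": 53},
                    ],
                },
            ],
        },
    }


print(json.dumps(egress_policy(), indent=2))
```

`kubectl` accepts JSON manifests, so the output can be piped to
`kubectl apply --dry-run=client -f -` for a quick check.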

**Redis** — The gateway needs to remember which pod is handling which session.
When a request arrives, it looks up the session ID in Redis to find the pod IP
and routes traffic there. Redis persists to disk so mappings survive gateway
restarts.

**Standby pool** — Pods take 10–30 seconds to start (image pull + container
boot). The gateway pre-warms a configurable number of standby pods so new
sessions can claim one instantly instead of waiting. After a pod is claimed,
the pool replenishes in the background.
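
One way to sketch the claim-then-replenish cycle with `asyncio`. `StandbyPool`
and the `spawn` coroutine are hypothetical, and the pool is held in memory for
brevity; [`gateway/k8s.py`](./gateway/k8s.py) may track standby pods
differently.

```python
import asyncio
import itertools
from collections import deque
from typing import Awaitable, Callable


class StandbyPool:  # hypothetical, not the class in gateway/k8s.py
    def __init__(self, size: int, spawn: Callable[[], Awaitable[str]]):
        self.size = size
        self.spawn = spawn
        self.ready: deque = deque()
        self.refills: set = set()  # strong refs so tasks aren't collected
        self._lock = asyncio.Lock()

    async def replenish(self) -> None:
        # The lock stops overlapping refills from overshooting `size`.
        async with self._lock:
            while len(self.ready) < self.size:
                self.ready.append(await self.spawn())

    async def claim(self) -> str:
        # Warm path if a pod is ready, cold start otherwise.
        pod = self.ready.popleft() if self.ready else await self.spawn()
        task = asyncio.create_task(self.replenish())
        self.refills.add(task)
        task.add_done_callback(self.refills.discard)
        return pod


async def demo() -> tuple:
    counter = itertools.count(1)

    async def spawn() -> str:
        await asyncio.sleep(0.01)  # stands in for image pull + boot
        return f"agent-standby-{next(counter)}"

    pool = StandbyPool(2, spawn)
    await pool.replenish()
    claimed = await pool.claim()
    await asyncio.gather(*pool.refills)
    return claimed, list(pool.ready)


print(asyncio.run(demo()))
# ('agent-standby-1', ['agent-standby-2', 'agent-standby-3'])
```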

## Prerequisites

| Tool | What it's for |
|------|---------------|
| [kind](https://kind.sigs.k8s.io/) | Local Kubernetes cluster in Docker |
| [kubectl](https://kubernetes.io/docs/tasks/tools/) | Applying manifests, inspecting the cluster |
| [docker](https://docs.docker.com/get-docker/) | Building container images |
| `openssl` | Generating the egress proxy's TLS certificate |
| `ANTHROPIC_API_KEY` | Your Anthropic API key, exported as an environment variable |

## Quickstart (local, with kind)

```bash
cd hosting/kubernetes
export ANTHROPIC_API_KEY=sk-ant-...
./kind-quickstart.sh
```

This builds the three images (agent, gateway, egress proxy), loads them into a
local `kind` cluster, applies every manifest, and port-forwards the gateway to
`localhost:8080`. It also generates bearer tokens for two demo tenants (`alice`
and `bob`) and prints them at the end. Export them for the commands below:

```bash
export ALICE_TOKEN=...   # printed by kind-quickstart.sh
export BOB_TOKEN=...
```

## Talk to it

Same path and request shape as Tiers 1 and 2. The base URL changes, and the
gateway now requires a bearer token that identifies the calling tenant:

```bash
curl -N -X POST http://localhost:8080/sessions/demo/messages \
  -H "Authorization: Bearer $ALICE_TOKEN" \
  -H 'Content-Type: application/json' \
  -d '{"prompt": "What tools do you have?"}'
```

The first request on a new `session_id` claims a standby pod (or spawns one if
the pool is empty). Subsequent requests with the same `session_id` route to the
same pod, so the agent sees a continuous conversation.
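
A sketch of that sticky routing, assuming a dict in place of Redis.
`resolve_pod`, `claim_pod`, and `release_pod` are hypothetical names, and the
handling of two simultaneous first requests is an illustration rather than a
description of the gateway's code.

```python
from typing import Callable


def resolve_pod(
    session_id: str,
    mapping: dict[str, str],             # stands in for Redis
    claim_pod: Callable[[], str],        # hypothetical: standby or fresh pod IP
    release_pod: Callable[[str], None],  # hypothetical: give back an unused pod
) -> str:
    pod_ip = mapping.get(session_id)
    if pod_ip is not None:
        return pod_ip  # known session: route to the same pod
    candidate = claim_pod()
    # Write only if nobody else mapped the session while we were claiming.
    winner = mapping.setdefault(session_id, candidate)
    if winner != candidate:
        release_pod(candidate)
    return winner


ips = iter(["10.0.0.5", "10.0.0.6"])
routes: dict[str, str] = {}
released: list[str] = []
first = resolve_pod("demo", routes, lambda: next(ips), released.append)
second = resolve_pod("demo", routes, lambda: next(ips), released.append)
print(first, second)  # 10.0.0.5 10.0.0.5
```

Against Redis, `SET key value NX` gives the same write-if-absent behavior as
`setdefault`.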

The session now belongs to `alice` — the gateway records the creating tenant in
Redis and checks it on every subsequent request. The same call with
`$BOB_TOKEN` returns `403 {"detail":"session belongs to another tenant"}`, and
a request with no token returns `401`. The tenant map is a static
`token:tenant,token:tenant` string in the `gateway-tenants` secret; swap the
`authenticate()` stub in [`gateway/main.py`](./gateway/main.py) for your IdP to
derive the tenant from a real credential instead.
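
A minimal sketch of the two checks, assuming tokens contain no `:` or `,`.
The function names and `GatewayError` are hypothetical, and
a dict stands in for the ownership record in Redis; only the map format, the
status codes and the 403 message come from the behavior described above.

```python
import hmac
from typing import Optional


class GatewayError(Exception):  # hypothetical stand-in for an HTTP error
    def __init__(self, status: int, detail: str = ""):
        super().__init__(detail)
        self.status = status


def parse_tenants(raw: str) -> dict[str, str]:
    """Parse 'token:tenant,token:tenant' into {token: tenant}."""
    pairs = (item.strip().split(":", 1) for item in raw.split(",") if item.strip())
    return {token: tenant for token, tenant in pairs}


def tenant_for(header: Optional[str], tenants: dict[str, str]) -> str:
    """Map an Authorization header to a tenant, or raise a 401."""
    scheme, _, token = (header or "").partition(" ")
    if scheme.lower() == "bearer":
        for known, tenant in tenants.items():
            # Constant-time comparison avoids leaking tokens through timing.
            if hmac.compare_digest(known.encode(), token.encode()):
                return tenant
    raise GatewayError(401)


def check_owner(session_id: str, tenant: str, owners: dict[str, str]) -> None:
    """The first caller becomes the owner; any other tenant gets a 403."""
    if owners.setdefault(session_id, tenant) != tenant:
        raise GatewayError(403, "session belongs to another tenant")


tenants = parse_tenants("tok-a:alice,tok-b:bob")
owners: dict[str, str] = {}
check_owner("demo", tenant_for("Bearer tok-a", tenants), owners)
print(owners)  # {'demo': 'alice'}
```

Keeping identity and ownership in separate functions is what lets an IdP
replace the token lookup without touching the ownership check.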

Watch the machinery work:

```bash
kubectl -n claude-agent get pods -w
# you'll see agent-standby-* pods appear, then one flip to active when you curl
```

To end a session, go through the gateway so the Redis mapping is cleaned up
(owner-only, like every other session operation):

```bash
curl -X DELETE http://localhost:8080/sessions/demo \
  -H "Authorization: Bearer $ALICE_TOKEN"
```

(`kubectl delete pod` works too, but leaves a stale `session → pod-IP` entry
in Redis until the next request on that session fails with a 502.)
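
Roughly how that stale entry could be cleared, assuming the gateway drops the
mapping when the pod is unreachable. `forward` and `send` are hypothetical
names, and a dict stands in for Redis.

```python
from typing import Callable


def forward(
    session_id: str,
    mapping: dict[str, str],      # stands in for Redis
    send: Callable[[str], str],   # hypothetical: relay the request to a pod IP
) -> tuple[int, str]:
    try:
        return 200, send(mapping[session_id])
    except OSError:
        # The pod is unreachable: drop the mapping so the next request can
        # be assigned a fresh pod, and report this one as a bad gateway.
        mapping.pop(session_id, None)
        return 502, ""


def dead_pod(pod_ip: str) -> str:
    raise ConnectionRefusedError(pod_ip)


routes = {"demo": "10.0.0.5"}
status, _ = forward("demo", routes, dead_pod)
print(status, routes)  # 502 {}
```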

## Verify the egress lockdown

The agent runs code the model decides to run. The egress proxy + NetworkPolicy
mean a prompt-injected agent still can't reach arbitrary hosts. Prove it:

> `kind-quickstart.sh` installs Calico because kind's default CNI (kindnet)
> doesn't enforce NetworkPolicy. On GKE/EKS/AKS or any Calico/Cilium cluster,
> enforcement is on by default and this section works unchanged.

```bash
AGENT_POD=$(kubectl -n claude-agent get pods -l role=agent \
  -o jsonpath='{.items[0].metadata.name}')

# This should FAIL — Calico drops the route to anything except egress-proxy.
# (The agent image is slim and has no curl, so we use Python's socket.)
kubectl -n claude-agent exec "$AGENT_POD" -- python3 -c \
  "import socket; socket.setdefaulttimeout(5); socket.create_connection(('example.com',443)); print('REACHED — policy NOT enforcing')"
```

Expected: `OSError: [Errno 101] Network is unreachable` (or a timeout) and a
non-zero exit. The positive control — that the egress-proxy path *is* open —
was already proven by the curl above returning model output.
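
To run both controls in one pass, a small probe along these lines should work.
It assumes the proxy's Service is reachable as `egress-proxy` from the agent's
namespace; `can_connect` and `lockdown_holds` are hypothetical helpers.

```python
import socket


def can_connect(host: str, port: int, timeout: float = 5.0) -> bool:
    """Return True if a TCP connection to host:port succeeds."""
    try:
        with socket.create_connection((host, port), timeout=timeout):
            return True
    except OSError:  # covers refusals, timeouts, and DNS failures
        return False


def lockdown_holds(
    allowed: tuple = ("egress-proxy", 443),  # assumed Service name
    blocked: tuple = ("example.com", 443),
) -> bool:
    """True only if the proxy is reachable and the outside host is not."""
    return can_connect(*allowed) and not can_connect(*blocked)
```

Save it as `probe.py` with `print(lockdown_holds())` appended, then pipe it in
with `kubectl -n claude-agent exec -i "$AGENT_POD" -- python3 - < probe.py`.
Requiring the proxy connection to succeed keeps a pod with no network at all
from passing as "locked down".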

## Standby pool

`STANDBY_POOL_SIZE` (in the `agent-config` ConfigMap) controls how many warm
pods the gateway keeps ready. Check current state (any valid tenant token):

```bash
curl http://localhost:8080/api/pool -H "Authorization: Bearer $ALICE_TOKEN"
```

## Persistence

`server.py` persists transcripts (and its caller-ID → SDK-ID map) to
`CLAUDE_CONFIG_DIR=/data`. In this tier that's the pod's ephemeral filesystem,
so:

- **While the pod is alive** (within the idle-timeout window), follow-up
  messages resume the conversation exactly as in Tiers 1 and 2.
- **After the pod is reaped**, `/data` is gone. The next message on that
  `session_id` gets a fresh pod with no history.

For a cookbook demo this is fine — sessions outlive the curl, not the cluster.
For production you need durable storage that survives pod recycle. Two options:

1. **Mount a PersistentVolumeClaim** at `/data` instead of the pod's local
   disk, and have the gateway reattach the same PVC when a session returns.
   Works with `server.py` as-is, but couples each session to a volume in one
   zone.
2. **Mirror `/data` to external storage** with the SDK's
   [`SessionStore`](https://code.claude.com/docs/en/agent-sdk/session-storage):
   the local-disk write still happens first; the store is a mirror, and
   `mirror_error` is non-fatal. This is the approach the notebook's
   *Making it production-ready* section describes — it needs a small hook in
   `server.py` that the cookbook hasn't grown yet.
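
The write ordering in option 2 can be sketched without the SDK. This is not the
`SessionStore` API: `append_transcript`, the `mirror` callback, and the
one-JSONL-file-per-session layout are assumptions that only illustrate "local
write first, mirror failure non-fatal".

```python
import logging
import tempfile
from pathlib import Path
from typing import Callable

log = logging.getLogger("mirror")


def append_transcript(
    data_dir: Path,
    session_id: str,
    line: str,
    mirror: Callable[[str, str], None],  # hypothetical external-store write
) -> bool:
    """Append locally, then mirror. Return whether the mirror succeeded."""
    path = data_dir / f"{session_id}.jsonl"  # assumed file layout
    with path.open("a", encoding="utf-8") as f:
        f.write(line + "\n")  # a failure here propagates to the caller
    try:
        mirror(session_id, line)
    except Exception:
        # The session keeps going; only durability is degraded.
        log.warning("mirror failed for %s", session_id)
        return False
    return True


def store_down(session_id: str, line: str) -> None:
    raise ConnectionError("external store unavailable")


data = Path(tempfile.mkdtemp())  # stands in for /data
mirrored = append_transcript(data, "demo", '{"role": "user"}', store_down)
print(mirrored)  # False
```

Mirroring only covers the write side; a fresh pod would also need to load the
session back from the store before it can resume.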

## Deploying to your own cluster

`kind` proves the topology; the manifests are cloud-agnostic. To run on EKS,
AKS, GKE, OpenShift, or bare metal, swap the image registry and the front door:

```bash
REG=your.registry.example.com/claude-agent     # ECR, ACR, GHCR, Artifact Registry, ...

# 1. Build and push the three images
docker build -t $REG/agent:latest -f ../Dockerfile ..
docker build -t $REG/gateway:latest ./gateway
docker build -t $REG/egress-proxy:latest ./egress-proxy
docker push $REG/agent:latest $REG/gateway:latest $REG/egress-proxy:latest

# 2. TLS certs for the egress proxy
./generate-certs.sh

# 3. Namespace + secrets + config
kubectl apply -f manifests/namespace.yaml
kubectl -n claude-agent create secret generic anthropic-api-key \
    --from-literal=ANTHROPIC_API_KEY="$ANTHROPIC_API_KEY"
kubectl -n claude-agent create secret generic gateway-tenants \
    --from-literal=GATEWAY_TENANTS="$(openssl rand -hex 16):tenant-a,$(openssl rand -hex 16):tenant-b"
kubectl -n claude-agent create secret generic egress-proxy-tls \
    --from-file=ca.crt=certs/ca.crt \
    --from-file=proxy.crt=certs/proxy.crt \
    --from-file=proxy.key=certs/proxy.key
kubectl -n claude-agent create configmap agent-config \
    --from-literal=AGENT_IMAGE=$REG/agent:latest \
    --from-literal=STANDBY_POOL_SIZE=2

# 4. Apply manifests with your registry substituted
for f in manifests/*.yaml; do
  sed "s|REGISTRY_URL|$REG|g" "$f" | kubectl apply -f -
done
```

> If you later change `$REG`, recreate the `agent-config` ConfigMap as well —
> the gateway reads `AGENT_IMAGE` from it when spawning agent pods, so re-running
> the `sed` over the manifests alone won't repoint them.

Then expose the `gateway` Service through whatever your cluster uses for
ingress — a cloud LoadBalancer, an Ingress controller, or a service mesh
gateway. Three things vary by environment:

- **Registry auth** — your nodes need pull credentials for `$REG`
  (`imagePullSecrets`, IRSA/Workload Identity, or a public registry).
- **NetworkPolicy enforcement** — the egress lockdown only works if your CNI
  enforces `NetworkPolicy` (Cilium, Calico, GKE Dataplane V2, EKS with the
  VPC CNI policy add-on). On a CNI that ignores it, agent pods can reach the
  internet.
- **TLS + auth in front of the gateway** — the static `GATEWAY_TENANTS` token
  map is a stand-in for real credentials. Put your IdP / API gateway in front
  before exposing this publicly.

## What this doesn't give you

- A real identity provider. The gateway *does* enforce per-tenant session
  ownership — each bearer token in `GATEWAY_TENANTS` maps to a tenant, the
  creating tenant owns the session, and other tenants get a 403 — but the
  tokens themselves are a static map with no issuance, rotation, revocation,
  or per-tenant RBAC. Swap `authenticate()` for your IdP; the ownership
  checks don't change.
- Durable session storage (see [Persistence](#persistence)).
- Gateway autoscaling or multi-region routing.
- DNS-level egress control — port 53 stays open to any resolver so node-local
  DNS caches keep working, which leaves DNS tunneling as a residual
  exfiltration channel. The note in
  [`manifests/network-policy.yaml`](./manifests/network-policy.yaml) shows how
  to tighten it if your cluster talks to kube-dns/CoreDNS directly.
- Hardened supporting services — the gateway, Redis, and nginx run as their
  stock images' default (root) users. The hardening budget went to the agent
  pods, which are the ones running model-driven code; lock down the rest to
  your org's baseline before production.
- Observability beyond what
  [`OTEL_EXPORTER_OTLP_ENDPOINT`](https://code.claude.com/docs/en/agent-sdk/observability)
  gives you for free.
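
For the DNS item, a tightened egress rule might look like this sketch. It
assumes cluster DNS runs in `kube-system` with the common `k8s-app: kube-dns`
label and that no node-local cache is in use; `cluster_dns_only` is a
hypothetical helper, and the note in the manifest remains the reference.

```python
import json


def cluster_dns_only() -> dict:
    """Egress rule allowing port 53 only to the cluster DNS pods."""
    return {
        "to": [
            {
                # Both selectors in ONE peer entry are ANDed together; as two
                # separate entries they would be ORed and match far more pods.
                "namespaceSelector": {
                    "matchLabels": {"kubernetes.io/metadata.name": "kube-system"}
                },
                # Assumed label; check your cluster's DNS Deployment.
                "podSelector": {"matchLabels": {"k8s-app": "kube-dns"}},
            }
        ],
        "ports": [
            {"protocol": "UDP", "port": 53},
            {"protocol": "TCP", "port": 53},
        ],
    }


print(json.dumps(cluster_dns_only(), indent=2))
```

This blocks direct traffic to outside resolvers, but tunneling can still work
if cluster DNS forwards arbitrary external names upstream.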

## Teardown

```bash
./teardown.sh        # kind delete cluster + remove certs/
```

## Layout

```
kubernetes/
├── README.md
├── kind-quickstart.sh         # local end-to-end on kind
├── teardown.sh
├── generate-certs.sh          # self-signed CA + proxy cert for egress-proxy
├── gateway/
│   ├── main.py                # FastAPI: route + reap
│   ├── k8s.py                 # pod lifecycle + standby pool
│   ├── proxy.py               # SSE relay
│   ├── requirements.txt
│   └── Dockerfile
├── egress-proxy/
│   ├── nginx.conf
│   └── Dockerfile
└── manifests/
    ├── namespace.yaml
    ├── redis.yaml
    ├── egress-proxy.yaml
    ├── gateway.yaml           # SA + RBAC + Deployment + Service
    └── network-policy.yaml
```
