# Tier 2 — Modal

Runs the **same** `hosting/Dockerfile` image on [Modal](https://modal.com) via
`modal.Sandbox`. You get a public HTTPS URL, scale-to-zero, and no
infrastructure to manage.

## Prerequisites

```bash
pip install modal
modal setup            # opens a browser to authenticate
modal secret create anthropic ANTHROPIC_API_KEY="$ANTHROPIC_API_KEY"
```

## Deploy

```bash
cd claude_agent_sdk/
python hosting/modal/modal_app.py
```

This builds the Dockerfile remotely on Modal (with `claude_agent_sdk/` as the
build context, same as a local build), starts a sandbox running `serve`, and
prints a tunnel URL.
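
To avoid copying values by hand, you can parse the script's `url:` and `token:`
lines into environment variables. This is a minimal sketch, assuming each line
has the form `key: value` with whitespace after the colon and that the script
exits after printing. `deploy_field` and `deploy.log` are hypothetical names.

```bash
# Hypothetical helper: print the value that follows "<key>:" on stdin.
# Assumes lines shaped like "url: https://..." (whitespace after the colon).
deploy_field() {
  awk -v key="$1:" '$1 == key { print $2; exit }'
}

# Usage, from claude_agent_sdk/ (deploy.log is a hypothetical file name):
#   python hosting/modal/modal_app.py | tee deploy.log
#   export MODAL_URL="$(deploy_field url < deploy.log)"
#   export MODAL_TOKEN="$(deploy_field token < deploy.log)"
```

`deploy.log` will contain the bearer token, so keep it out of version control.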

## Talk to it

The deploy script prints a `url:` line and a `token:` line; export their values
as `MODAL_URL` and `MODAL_TOKEN`. The tunnel URL is public, so the server
requires the bearer token on the messages endpoint (only `/health` is open):

```bash
curl -N -X POST "$MODAL_URL/sessions/demo-1/messages" \
  -H "Authorization: Bearer $MODAL_TOKEN" \
  -H 'Content-Type: application/json' \
  -d '{"prompt":"What are the latest AI agent trends?"}'
```
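
You can confirm the split between open and protected routes by calling both
without a token. The sketch below prints the status code of each call, so you
can check that `/health` answers and that an unauthenticated message is
rejected. `check_auth` and the `auth-check` session ID are
hypothetical names.

```bash
# Hypothetical helper: print the status of /health and of a message sent without a token.
check_auth() {
  local base="$1" health messages
  # -w prints the HTTP status code; curl reports 000 if it got no response.
  health=$(curl -s -o /dev/null -w '%{http_code}' --max-time 10 \
    "$base/health" || true)
  # Deliberately no Authorization header; "auth-check" is a made-up session ID.
  messages=$(curl -s -o /dev/null -w '%{http_code}' --max-time 10 -X POST \
    -H 'Content-Type: application/json' -d '{"prompt":"ping"}' \
    "$base/sessions/auth-check/messages" || true)
  echo "health=$health messages=$messages"
}

# Usage:
#   check_auth "$MODAL_URL"
```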

## Persistence

By default `modal_app.py` mounts a `modal.Volume` at `/data` and uses the same
`CLAUDE_CONFIG_DIR` trick as tier 1. Session transcripts land on the volume, so
they survive sandbox restarts.
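
One way to check this is to tell the agent something, replace the sandbox, and
ask about it under the same session ID. This is a rough sketch, assuming the
server resumes a conversation when a session ID is reused and that a redeploy
mounts the same volume. `ask` and the `persist-1` session ID are hypothetical
names.

```bash
# Hypothetical helper: POST a prompt ($2) to a session ($1).
# The prompt is spliced into JSON as-is, so avoid quotes and backslashes in it.
ask() {
  curl -sN -X POST "$MODAL_URL/sessions/$1/messages" \
    -H "Authorization: Bearer $MODAL_TOKEN" \
    -H 'Content-Type: application/json' \
    -d "{\"prompt\":\"$2\"}"
}

# Usage (assumes reusing a session ID resumes its transcript):
#   ask persist-1 "Remember the word heron."
#   ...stop the sandbox, redeploy, re-export MODAL_URL and MODAL_TOKEN...
#   ask persist-1 "Which word did I ask you to remember?"
```

Don't use `teardown.py` for the stop step: it removes the volume you are
testing.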

> **Note:** `modal.Volume` has explicit commit semantics: other sandboxes do not
> see a write until it has been committed. If many sandboxes write sessions
> concurrently and you see lost writes, switch to a
> [`SessionStore`](https://code.claude.com/docs/en/agent-sdk/session-storage)
> backed by Modal `Dict` or an external store. Tier 3 takes the same approach.

## Liveness

Modal keeps the sandbox running until the `timeout=` passed to `Sandbox.create`
expires; it does not probe `GET /health`. If the server inside dies, the sandbox
stays up and requests fail until the timeout reaps it. For anything longer-lived
than a demo, point your own monitoring at `/health` and recreate the sandbox
when it stops answering.
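
A minimal sketch of that monitor, assuming a healthy server returns a success
status on `/health` and that rerunning `modal_app.py` is how you recreate the
sandbox. `wait_until_down` is a hypothetical name, and the defaults (3 failures,
30 seconds apart) are arbitrary starting points.

```bash
# Hypothetical helper: block until /health fails several times in a row.
# Arguments: base URL, consecutive failures (default 3), seconds between probes (default 30).
wait_until_down() {
  local url="$1" max="${2:-3}" interval="${3:-30}" fails=0
  while [ "$fails" -lt "$max" ]; do
    # -f makes curl exit non-zero on HTTP 4xx/5xx as well as on network errors.
    if curl -fsS --max-time 5 -o /dev/null "$url/health"; then
      fails=0                  # any success resets the streak
    else
      fails=$((fails + 1))
    fi
    if [ "$fails" -lt "$max" ]; then sleep "$interval"; fi
  done
  echo "health check failed $fails times in a row"
}

# Usage, from claude_agent_sdk/ (assumes a redeploy recreates the sandbox):
#   wait_until_down "$MODAL_URL" && python hosting/modal/modal_app.py
```

Requiring consecutive failures keeps a single dropped request from triggering a
redeploy. The sketch does not stop the old sandbox, which stays up until its
timeout, and clients may need the URL and token printed by the new deploy.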

## Teardown

```bash
python hosting/modal/teardown.py
```

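Run this from `claude_agent_sdk/`. It stops the sandboxes and removes the volume
so you're not billed for idle resources. Removing the volume also deletes the
session transcripts stored on it.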
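
If you want to keep the transcripts, copy the volume's contents out first. This
sketch assumes `modal volume get` in your CLI version downloads a directory
recursively when given `/` as the remote path. `backup_then_teardown` is a
hypothetical name; look up the real volume name with `modal volume list`.

```bash
# Hypothetical helper: tear down only if the backup succeeded.
# Arguments: volume name, local destination directory.
backup_then_teardown() {
  local volume="$1" dest="$2"
  # Assumes "/" selects the whole volume for a recursive download.
  mkdir -p "$dest" &&
    modal volume get "$volume" / "$dest" &&
    python hosting/modal/teardown.py
}

# Usage, from claude_agent_sdk/ (both arguments are placeholders):
#   backup_then_teardown "$VOLUME_NAME" ./volume-backup
```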
